---
name: testdino-audit
description: Use only when the user explicitly asks for a TestDino audit of Playwright automated test code. Routes through the audit tools the TestDino MCP server exposes (get_audit_report + submit_audit_report, or the legacy test_audit). For generic code review or non-Playwright targets, do a normal review instead.
---

# TestDino Audit

Use the TestDino audit flow only when the user explicitly asks for a TestDino audit.

Rules:

- If the user asks for a generic review or audit, do a normal review in chat.
- If the user explicitly asks for a TestDino audit and the target is Playwright code, use the audit tools below.
- If the user names TestDino but the target is not Playwright code, explain that the TestDino audit flow is for Playwright automated tests and offer a normal review instead.
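
The rules above amount to a small decision table. This is a minimal sketch, assuming the request has already been reduced to three yes/no facts. `Route`, `choose_route`, and the parameter names are hypothetical and are not part of TestDino.

```python
from enum import Enum


class Route(Enum):
    """Hypothetical labels for the three outcomes in the rules."""

    NORMAL_REVIEW = "normal review in chat"
    TESTDINO_AUDIT = "TestDino audit tools"
    EXPLAIN_AND_OFFER = "explain the Playwright scope, offer a normal review"


def choose_route(
    names_testdino: bool,
    asks_for_testdino_audit: bool,
    target_is_playwright: bool,
) -> Route:
    """Hypothetical helper that maps a request to one outcome."""
    # The audit flow needs both an explicit request and a Playwright target.
    if asks_for_testdino_audit and target_is_playwright:
        return Route.TESTDINO_AUDIT
    # TestDino came up, but the target is outside the audit flow's scope.
    if (names_testdino or asks_for_testdino_audit) and not target_is_playwright:
        return Route.EXPLAIN_AND_OFFER
    # Everything else stays a normal review.
    return Route.NORMAL_REVIEW
```

A Playwright target alone does not trigger the audit flow: without an explicit TestDino audit request, the sketch falls through to a normal review.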

Tool selection (use whichever audit tools the TestDino MCP server exposes):

- If `get_audit_report` and `submit_audit_report` are available, prefer those (the current split tools).
- If only the legacy `test_audit` tool is available, use it instead (it takes an `action` parameter).
- Do not invent a tool that is not in the available tool list.
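
The selection order can be sketched as a check against the server's tool list. The tool names come from this skill. `select_audit_tools` and its return values are hypothetical.

```python
from typing import Iterable, Optional

SPLIT_TOOLS = {"get_audit_report", "submit_audit_report"}
LEGACY_TOOL = "test_audit"


def select_audit_tools(available: Iterable[str]) -> Optional[str]:
    """Hypothetical helper: return "split", "legacy", or None."""
    names = set(available)
    # Prefer the split tools, but only when both are exposed.
    if SPLIT_TOOLS <= names:
        return "split"
    # Use the legacy tool when it is the only audit tool available.
    if LEGACY_TOOL in names and not (SPLIT_TOOLS & names):
        return "legacy"
    # Neither rule applies, so do not invent a tool name.
    return None
```

Returning `None` keeps the case where neither rule applies explicit instead of defaulting to a tool the server may not expose.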

Preferred flow:

1. Call `health` if `projectId` is not known.
2. Fetch the audit context (read-only). Do not write findings, a score, or report headings until this call returns.
   - New tools: `get_audit_report` with `action: "context"`.
   - Legacy: `test_audit` with `action: "analyze"` and no `score`.
3. Review the local Playwright target using the returned context, then write the findings to a local markdown file (e.g. `TEST-AUDIT.md`).
4. Submit the completed report (the score and the markdown report).
   - New tools: `submit_audit_report`.
   - Legacy: `test_audit` with `action: "analyze"` plus `score` and `markdownReport`.
5. Browse or retrieve previously submitted audits.
   - New tools: `get_audit_report` with `action: "list"` or `action: "get"`.
   - Legacy: `test_audit` with `action: "list"` or `action: "get"`.

Important:

- Keep generic reviews as normal chat reviews.
- Use the TestDino audit flow only for explicit TestDino audit requests.
- Limit this flow to Playwright automated test code.
