---
name: testdino-health
description: Use when the user wants to check TestDino connection status, validate their PAT, discover available organizations and projects, or find the right projectId. When the project context is ambiguous, always call this before any other TestDino tool.
---

# TestDino Health

Use TestDino's `health` tool first when the user wants to:

- check whether TestDino is connected
- list available organizations or projects
- find the right `projectId`
- validate that their personal access token (PAT) is working

Guidance:

- If `projectId` is unknown, call `health` before any project-specific TestDino action.
- From the `health` response, pick the organization and project that match the user's request.
- Reuse the chosen `projectId` for the rest of the conversation.
- Ask the user which organization or project they want only if the target is still ambiguous after `health`.
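
The guidance above can be sketched as a small resolver that calls `health` once, asks the user only when the match is ambiguous, and caches the chosen `projectId`. This is a minimal sketch, assuming the `health` response can be reduced to a list of projects. `Project`, its fields, `ProjectResolver`, `call_health`, `ask_user`, the substring matching, and the sample data are all hypothetical and are not TestDino's API or response schema.

```python
from __future__ import annotations

from dataclasses import dataclass
from typing import Callable


@dataclass(frozen=True)
class Project:
    """ASSUMPTION: hypothetical view of one project listed by `health`."""
    org: str
    name: str
    project_id: str


class ProjectResolver:
    """Hypothetical helper: picks a projectId once, then reuses it."""

    def __init__(
        self,
        call_health: Callable[[], list[Project]],      # stand-in for the `health` tool
        ask_user: Callable[[list[Project]], Project],  # stand-in for a clarifying question
    ) -> None:
        self._call_health = call_health
        self._ask_user = ask_user
        self._project_id: str | None = None

    def resolve(self, hint: str = "") -> str:
        # Reuse the projectId chosen earlier in the conversation.
        if self._project_id is not None:
            return self._project_id

        # projectId is unknown, so call `health` first.
        projects = self._call_health()
        if not projects:
            raise LookupError("health returned no accessible projects")

        # ASSUMPTION: case-insensitive substring match; an empty hint matches all.
        needle = hint.lower()
        matches = [
            p for p in projects
            if needle in p.org.lower() or needle in p.name.lower()
        ]

        # Ask only when there is not exactly one match.
        if len(matches) == 1:
            chosen = matches[0]
        else:
            chosen = self._ask_user(matches or projects)

        self._project_id = chosen.project_id
        return self._project_id


# Hypothetical sample data standing in for a real `health` response.
SAMPLE = [
    Project("acme", "web-e2e", "proj-web"),
    Project("acme", "mobile-e2e", "proj-mobile"),
]

resolver = ProjectResolver(lambda: SAMPLE, ask_user=lambda options: options[0])
print(resolver.resolve("mobile"))  # proj-mobile (single match, no question asked)
print(resolver.resolve())          # proj-mobile (cached, health not called again)
```

When the hint matches nothing, the sketch offers every accessible project instead of guessing one.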

What `health` confirms:

- PAT validation status
- connection status
- organization access
- project access
- available modules for each project
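
One way to use these five results is to check them in order and report the first one that blocks a project-specific action. This is a minimal sketch, assuming the response has already been parsed into plain fields. `HealthReport`, its field names, `first_blocker`, the check order, the messages, and the sample values are hypothetical and are not TestDino's actual schema.

```python
from __future__ import annotations

from dataclasses import dataclass


@dataclass
class HealthReport:
    """ASSUMPTION: hypothetical fields, one per item that `health` confirms."""
    pat_valid: bool
    connected: bool
    organizations: list[str]
    # Keys cover project access; values cover the modules of each project.
    modules_by_project: dict[str, list[str]]


def first_blocker(report: HealthReport, project_id: str, module: str) -> str | None:
    """Return the first failing check, or None when all checks pass."""
    if not report.pat_valid:
        return "PAT is not valid"
    if not report.connected:
        return "TestDino is not connected"
    if not report.organizations:
        return "no accessible organizations"
    if project_id not in report.modules_by_project:
        return f"no access to project {project_id}"
    if module not in report.modules_by_project[project_id]:
        return f"module {module} is not available for {project_id}"
    return None


# Hypothetical sample values.
report = HealthReport(
    pat_valid=True,
    connected=True,
    organizations=["acme"],
    modules_by_project={"proj-web": ["module-a"]},
)
print(first_blocker(report, "proj-web", "module-a"))  # None
print(first_blocker(report, "proj-api", "module-a"))  # no access to project proj-api
```

Stopping at the first failure gives the user one concrete problem to fix, since the later checks mean little while the PAT or connection is broken.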
