---
name: testdino-manual-runs
description: Use when the user wants to manage a manual execution run or update case-level results inside a run — listing runs, creating runs for a release, inspecting a run, assigning cases, or marking case results (passed/failed/blocked/skipped/retest/untested). Accepts counter-style IDs like RUN-12 and TC-156.
---

# TestDino Manual Runs

Use TestDino manual-run tools when the user wants to manage a manual execution run or update case-level results inside a run.

Preferred flow:

1. Call `health` if `projectId` is not known.
2. Use `list_manual_runs` to discover runs by name, state, release, environment, or tags.
3. Use `get_manual_run` to inspect one run's metadata and rollup stats.
4. Use `create_manual_run` or `update_manual_run` for run-level metadata changes.
5. Use `list_run_test_cases` before changing any individual case in a run.
6. Use `update_run_test_case` to assign a case, change its result, or update elapsed time.

Important details:

- `runId` accepts an internal ID or a counter-style ID like `RUN-12`.
- `rtcRef` accepts the run test case row ID, a case key like `TC-156`, or the underlying test case ID.
- `updates.assigneeUserId` accepts a user ID or an email address.
- `updates.result` accepts either the display form or the canonical form; prefer canonical values such as `passed`, `failed`, `blocked`, `skipped`, `retest`, and `untested`, which are safest.
- For create and update payloads, `tags` and `linkedIssues` must be JSON arrays.
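
One possible way to apply these rules before sending a payload. The `as_array` helper and the tag values are hypothetical.

```python
import json
from typing import Iterable, List, Union


def as_array(value: Union[str, Iterable[str]]) -> List[str]:
    """Hypothetical helper: return a list so the field serializes as a JSON array."""
    if isinstance(value, str):
        # Split comma-separated user input and drop empty entries.
        return [part.strip() for part in value.split(",") if part.strip()]
    return list(value)


# Case-level update: counter-style IDs, an email assignee, a canonical result.
case_update = {
    "runId": "RUN-12",
    "rtcRef": "TC-156",
    "updates": {
        "assigneeUserId": "alice@example.com",
        "result": "passed",
    },
}

# Run-level fields: arrays, not comma-separated strings (hypothetical tags).
run_fields = {"tags": as_array("smoke, regression"), "linkedIssues": []}

print(json.dumps(run_fields))
# {"tags": ["smoke", "regression"], "linkedIssues": []}
```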

Good requests for this skill:

- list manual runs for a release
- create a manual run for sprint MS-12
- show all test cases in run RUN-12
- assign TC-156 in RUN-12 to alice@example.com
- mark TC-156 as passed in RUN-12
