---
name: testdino-manual-tests
description: Use when the user wants to create, update, or browse manual QA test cases and suites in TestDino (not for manual execution runs). Covers list_manual_test_suites, list_manual_test_cases, get_manual_test_case, create_manual_test_case, update_manual_test_case, create_manual_test_suite.
---

# TestDino Manual Tests

Use TestDino manual-test tools when the user wants to create, update, or browse manual QA cases and suites.

Preferred flow:

1. Call `health` to resolve `projectId` if it is not already known.
2. Use `list_manual_test_suites` to find the destination suite if it is not already known.
3. Use `list_manual_test_cases` or `get_manual_test_case` to inspect existing cases.
4. Use `create_manual_test_case`, `update_manual_test_case`, or `create_manual_test_suite` to make the requested change.

Boundary:

- This skill covers manual test cases and suites only.
- Manual execution runs are a separate workflow; use the manual-run tools for them.

Good requests for this skill:

- create a manual test case
- update preconditions or steps
- list manual cases in a suite
- create a new manual test suite

Common filters for listing manual test cases (from the docs):

- search
- suite
- status
- priority
- severity
- type
- layer
- behavior
- automation status
- tags
- flaky flag

When creating or updating a case:

- confirm or resolve the target suite first
- include steps, preconditions, and postconditions when the user provides them
- preserve existing fields on updates by sending only the fields that should change
- send fields such as tags as arrays, not strings, when the MCP payload requires arrays
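
The last two rules can be sketched as a small diff against the case returned by `get_manual_test_case`. The helpers and the comma-separated tag input are for illustration, and the sketch covers the case where the MCP payload requires `tags` as an array.

```python
from typing import Iterable, Union


def to_tag_list(tags: Union[str, Iterable[str]]) -> list:
    """Hypothetical helper: normalize "a, b" or ["a", "b"] to a clean list."""
    parts = tags.split(",") if isinstance(tags, str) else tags
    return [tag.strip() for tag in parts if tag.strip()]


def build_update(current: dict, desired: dict) -> dict:
    """Hypothetical helper: return only the fields whose values differ."""
    desired = dict(desired)  # copy so the caller's dict is not modified
    if "tags" in desired:
        desired["tags"] = to_tag_list(desired["tags"])
    return {key: value for key, value in desired.items() if current.get(key) != value}


# Made-up values.
current = {"preconditions": "User account exists", "priority": "medium", "tags": ["smoke"]}
desired = {"preconditions": "User account exists", "priority": "high", "tags": "smoke, auth"}

changes = build_update(current, desired)
print(changes)  # {'priority': 'high', 'tags': ['smoke', 'auth']}
```

`preconditions` is omitted because it did not change. If the result is empty, the `update_manual_test_case` call can be skipped.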
