---
name: testdino-releases
description: Use when the user wants to browse, inspect, create, or update releases/milestones in a TestDino project. Covers list_releases, get_release, create_release, and update_release. Accepts counter-style IDs like MS-12.
---

# TestDino Releases

Use TestDino release tools when the user wants to browse, inspect, create, or update releases in a project.

Preferred flow:

1. Call `health` first if `projectId` is not known.
2. Use `list_releases` when the user needs to discover, filter, or look up releases.
3. Use `get_release` when the user already has a specific `releaseId` or needs full release details.
4. Use `create_release` to add a new release and `update_release` to change an existing one.
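
The flow above can be sketched as a small planner that returns tool names in call order. Only the tool names come from this skill. The `plan_calls` helper, the intent labels, and the `proj-123` ID are hypothetical, and calling `list_releases` to resolve a missing `releaseId` is an assumption.

```python
from typing import List, Optional


def plan_calls(
    intent: str,
    project_id: Optional[str] = None,
    release_id: Optional[str] = None,
) -> List[str]:
    """Hypothetical helper (not a TestDino API): list tool names in call order."""
    calls: List[str] = []

    # Call health first when projectId is not known.
    if project_id is None:
        calls.append("health")

    # The intent labels below are hypothetical names for the user's request.
    if intent == "browse":
        calls.append("list_releases")
    elif intent == "create":
        calls.append("create_release")
    elif intent in ("inspect", "update"):
        # Assumption: a missing releaseId is looked up with list_releases.
        if release_id is None:
            calls.append("list_releases")
        calls.append("get_release" if intent == "inspect" else "update_release")
    else:
        raise ValueError(f"unknown intent: {intent}")

    return calls


print(plan_calls("browse"))  # ['health', 'list_releases']
# "proj-123" is a hypothetical project ID.
print(plan_calls("inspect", "proj-123", "MS-12"))  # ['get_release']
```

When both IDs are already known, as in the `MS-12` call, the plan skips discovery and makes a single call.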

Important details:

- `releaseId` accepts either the internal ID or a counter-style ID like `MS-12`.
- `type` accepts either the display form or the canonical form; prefer the canonical lowercase value, since it is the safest choice.
- `linkedIssues` must be sent as a JSON array for create and update operations.

Example requests that fit this skill:

- list releases in a project
- show details for release MS-12
- create a sprint or iteration release
- update release dates or status
