---
name: testdino-runs
description: Use when the user wants to inspect automated test runs, list failed or flaky tests, debug a failing testcase with historical context, or filter runs by branch, commit, author, environment, browser, status, or tags. Includes list_testruns, get_run_details, list_testcase, get_testcase_details, and debug_testcase.
---

# TestDino Test Runs

Use TestDino tools when the user wants to inspect automated test results.

Preferred flow:

1. Call `health` if `projectId` is not known.
2. Use `list_testruns` to find the relevant run.
3. Use `get_run_details` to inspect one specific run.
4. Use `list_testcase` to list testcases (for example, the failed or flaky ones), or `get_testcase_details` to analyze a single testcase in depth.
5. Use `debug_testcase` when the user wants historical debugging context for a failing test.
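
The steps above can be sketched as a small planner that returns tool names in call order. This is a minimal sketch, assuming the agent tracks what it already knows about the request. `Context`, its fields, `plan_calls`, and the sample values are hypothetical; only the tool names come from this skill.

```python
from dataclasses import dataclass
from typing import List, Optional


@dataclass
class Context:
    """Hypothetical record of what the user has provided or asked for."""

    project_id: Optional[str] = None
    run_ref: Optional[str] = None  # run ID or counter, if known
    testcase_ref: Optional[str] = None
    wants_failure_analysis: bool = False
    wants_history: bool = False


def plan_calls(ctx: Context) -> List[str]:
    """Hypothetical helper: return the tool names to call, in order."""
    plan = []
    if ctx.project_id is None:
        plan.append("health")  # step 1: resolve the project
    if ctx.run_ref is None:
        plan.append("list_testruns")  # step 2: find the run
    plan.append("get_run_details")  # step 3: inspect that run
    if ctx.wants_failure_analysis:
        # Step 4 (assumption): go straight to details when the testcase is known.
        if ctx.testcase_ref is None:
            plan.append("list_testcase")
        else:
            plan.append("get_testcase_details")
    if ctx.wants_history:
        plan.append("debug_testcase")  # step 5: add historical context
    return plan


# Hypothetical values: the project and run are already known.
print(plan_calls(Context(project_id="demo", run_ref="42", wants_history=True)))
# ['get_run_details', 'debug_testcase']
```

Steps 1 and 2 are lookups, so the sketch skips them once the project and run are identified.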

Good requests for this skill:

- show failed runs on a branch
- inspect flaky tests
- summarize one test run
- debug a failing testcase with history
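
One plausible way to map these requests to a main tool is a lookup table. This is a minimal sketch, assuming `projectId` is already known. The pairings are an interpretation of this skill's guidance, and `REQUEST_TO_TOOL` and `main_tool` are hypothetical names.

```python
# Assumed pairing of each example request with the tool that does most of the work.
REQUEST_TO_TOOL = {
    "show failed runs on a branch": "list_testruns",
    "inspect flaky tests": "list_testcase",
    "summarize one test run": "get_run_details",
    "debug a failing testcase with history": "debug_testcase",
}


def main_tool(request: str) -> str:
    """Hypothetical helper: pick a tool for a normalized request string."""
    # Assumption: unrecognized requests start by locating a run.
    return REQUEST_TO_TOOL.get(request.strip().lower(), "list_testruns")


print(main_tool("Summarize one test run"))  # get_run_details
```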

Common filters listed in the TestDino docs:

- branch
- time interval
- author
- commit
- environment
- status
- browser
- error category
- tags

Choosing a tool:

- Use `health` at the start of a session when it is unclear which project the user means.
- Use `list_testruns` first when the user does not know the exact run ID or counter.
- Use `debug_testcase` when the user wants root-cause analysis and recommendations across historical runs, not just a single-run snapshot.
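
To see why history matters, note that two testcases can both fail in the latest run for different reasons. The sketch here counts pass/fail transitions as a simple stand-in heuristic; it is not how `debug_testcase` works internally. The `"passed"` and `"failed"` status strings, the labels, and `classify_history` are assumptions.

```python
from typing import List


def classify_history(statuses: List[str]) -> str:
    """Hypothetical heuristic over statuses ordered from oldest to newest.

    Assumes every status is either "passed" or "failed".
    """
    if not statuses:
        raise ValueError("at least one run is required")
    failures = statuses.count("failed")
    if failures == 0:
        return "stable"
    if failures == len(statuses):
        return "consistently failing"
    # Count how often the outcome changes between consecutive runs.
    flips = sum(a != b for a, b in zip(statuses, statuses[1:]))
    if flips == 1:
        # A single change points at one breaking or fixing event.
        return "regressed" if statuses[-1] == "failed" else "fixed"
    return "possibly flaky"


# Both illustrative histories end in a failure, so a snapshot looks identical.
print(classify_history(["passed", "passed", "failed"]))  # regressed
print(classify_history(["passed", "failed", "passed", "failed"]))  # possibly flaky
```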
