---
name: testdino-sessions
description: Use when the user wants to browse, inspect, create, or update exploratory testing sessions in TestDino — by state, status, session type, assignee, release, or tags. Covers list_sessions, get_session, create_session, and update_session. Accepts counter-style IDs like SES-12.
---

# TestDino Exploratory Sessions

Use the TestDino session tools when the user wants to browse, inspect, create, or update exploratory testing sessions.

Preferred flow:

1. Call `health` to find the `projectId` if it is not already known.
2. Use `list_sessions` to discover sessions by state, status, session type, assignee, release, or tags.
3. Use `get_session` to inspect one session in detail.
4. Use `create_session` to add a new session or `update_session` to change an existing one.

Important details:

- `sessionId` accepts an internal ID or a counter-style ID like `SES-12`.
- `assigneeUserId` accepts either a user ID or an email address.
- `state` accepts either the display form or the canonical form; prefer the canonical lowercase value, which is the safest.
- `tags` and `linkedIssues` must be JSON arrays when passed to `create_session` or `update_session`.

Good requests for this skill:

- list exploratory sessions in a project
- create an exploratory session for auth regression
- assign a session to alice@example.com
- update session state to under review
